# Claude apps gateway on AWS

Reference deployment artifacts for running the Claude apps gateway on AWS with
Amazon Bedrock as the upstream. The stack uses Amazon ECS on Fargate or Amazon
EKS for compute, Amazon RDS for PostgreSQL, AWS Secrets Manager, and IAM-role
authentication to Bedrock.
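
With IAM-role auth, the gateway's role needs permission to invoke Bedrock
models. Here is a minimal sketch of such a policy, covering both the
cross-region inference-profile ARNs and the underlying foundation-model ARNs.
The `bedrock_invoke_policy` helper, the region, and the account ID are
illustrative.

```shell
#!/bin/sh
set -eu

# Hypothetical helper: prints an IAM policy allowing Bedrock model invocation.
# Covers both the inference-profile ARNs and the foundation-model ARNs.
bedrock_invoke_policy() {
  region=${1:?usage: bedrock_invoke_policy REGION ACCOUNT_ID}
  account_id=${2:?usage: bedrock_invoke_policy REGION ACCOUNT_ID}
  cat <<EOF
{
  "Version": "2012-10-17",
  "Statement": [
    {
      "Effect": "Allow",
      "Action": [
        "bedrock:InvokeModel",
        "bedrock:InvokeModelWithResponseStream",
        "bedrock:CountTokens"
      ],
      "Resource": [
        "arn:aws:bedrock:${region}:${account_id}:inference-profile/us.anthropic.*",
        "arn:aws:bedrock:*::foundation-model/anthropic.*"
      ]
    }
  ]
}
EOF
}

# Example region and account ID; substitute your own.
bedrock_invoke_policy us-east-1 123456789012
```

Saved to a file, the output could be attached to the role with
`aws iam put-role-policy` (`--role-name`, `--policy-name`,
`--policy-document file://policy.json`).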

These files are provided as a working example rather than a supported production
deployment. Adapt them to your own environment.

- **Walkthrough**: https://code.claude.com/docs/en/claude-apps-gateway-on-aws
- **Related**: AWS-maintained samples for various customer environments at
  https://github.com/aws-samples/anthropic-on-aws/tree/main/claude-apps-gateway

| File | Purpose |
|---|---|
| `setup.sh` | Scripts the walkthrough end to end via the `aws` CLI |
| `Dockerfile` | Builds the runtime image for the `claude gateway` binary (bakes in `gateway.yaml`) |
| `gateway.yaml.example` | Gateway config template for AWS (Bedrock upstream, Okta as the identity provider) |
| `terraform/` | Provisions the full architecture (two-pass apply; see `terraform/README.md`) |
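
Because the image bakes in `gateway.yaml`, the config has to exist before the
build. The sketch below shows one way to enforce that order, assuming the
`Dockerfile` expects `gateway.yaml` next to it in the build context. The
`prepare_config` and `build_image` helpers are hypothetical and not part of
`setup.sh`.

```shell
#!/bin/sh
set -eu

# Hypothetical helper: creates gateway.yaml from the template,
# leaving an existing (possibly edited) file untouched.
prepare_config() {
  dir=$1
  if [ -e "$dir/gateway.yaml" ]; then
    echo "keeping $dir/gateway.yaml"
    return 0
  fi
  cp "$dir/gateway.yaml.example" "$dir/gateway.yaml"
  echo "created $dir/gateway.yaml"
}

# Hypothetical helper: refuses to build until gateway.yaml exists.
# Assumption: the Dockerfile and gateway.yaml share the same directory.
build_image() {
  dir=$1
  tag=$2
  if [ ! -f "$dir/gateway.yaml" ]; then
    echo "missing $dir/gateway.yaml" >&2
    return 1
  fi
  docker build -t "$tag" "$dir"
}
```

With these functions loaded in a shell, run `prepare_config .`, fill in
`gateway.yaml` for your environment, then run
`build_image . claude-gateway:local` (the tag is a placeholder). Later config
changes need a rebuild to reach the image.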
