# Claude apps gateway: Terraform (ECS Fargate)

Terraform equivalent of `../setup.sh`: provision and manage the gateway with
`terraform apply`. It covers the same scope ([walkthrough](https://code.claude.com/docs/en/claude-apps-gateway-on-aws) §1–7,
ECS track): security groups → task + execution IAM roles → ECR repository →
private-subnet RDS for PostgreSQL → Secrets Manager secrets → ECS Fargate
service behind an internal ALB. The VPC and private subnets are walkthrough
prerequisites, passed in as variables; unlike the GCP example, this module
creates no network.

## Files

| File | Purpose |
|------|---------|
| `versions.tf` | Provider pins (aws, random) |
| `variables.tf` | All inputs (defaults match `setup.sh`'s) |
| `main.tf` | Resources |
| `outputs.tf` | ALB DNS name + zone ID, image, roles, DB endpoint |
| `terraform.tfvars.example` | Copy to `terraform.tfvars` and edit |

## Prerequisites

1. **`../gateway.yaml` created and FULLY filled in.** Copy the template first
   (`cp ../gateway.yaml.example ../gateway.yaml`), then replace every `REPLACE_ME`
   (Terraform reads this file, and a precondition fails if any `REPLACE_ME` remains).
   Unlike the GCP example, there is no first pass with placeholders: the config is
   **baked into the image**, and `public_url` is your own internal hostname,
   which you choose up front (you already hold its ACM certificate).
   `gateway.yaml` is gitignored; the committed template is `gateway.yaml.example`.
2. The **prebuilt linux-x64 `claude` binary at `../claude`**: the Claude Code
   release binary, which includes the `gateway` subcommand (see the
   [walkthrough](https://code.claude.com/docs/en/claude-apps-gateway-on-aws)).
   For a checksum-verified fetch, follow the `DIST_URL`/`DIST_SHA256` download
   path in `../setup.sh`.
3. A **VPC with two+ private subnets** in different AZs and NAT egress, an **ACM
   certificate** for your internal gateway hostname, and **Bedrock model access**
   enabled in the console (cross-region `us.anthropic.*` profiles need it in each
   region the profile spans), with the one-time use case form submitted.
4. A **remote backend** for shared use (see "Remote state" below). State holds secrets, so never commit it.
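
The two local prerequisites (1 and 2) can be checked before any AWS call. A
minimal sketch, assuming the files sit in `..` as described above; `preflight`
is a hypothetical helper, not part of this module, and it only inspects the ELF
header rather than verifying a checksum:

```bash
# Hypothetical helper: fail fast on the local prerequisites.
# $1 is the aws/ directory (defaults to .., i.e. run from terraform/).
preflight() {
  local dir="${1:-..}" magic machine

  if [ ! -f "$dir/gateway.yaml" ]; then
    echo "missing $dir/gateway.yaml" >&2
    return 1
  fi
  # grep succeeds (and prints the offending lines) if a placeholder is left.
  if grep -n 'REPLACE_ME' "$dir/gateway.yaml" >&2; then
    echo "unfilled placeholders in $dir/gateway.yaml" >&2
    return 1
  fi

  if [ ! -f "$dir/claude" ]; then
    echo "missing $dir/claude" >&2
    return 1
  fi
  # ELF magic is 7f454c46; e_machine (offset 18, little-endian) is 3e00 on x86-64.
  magic=$(od -An -tx1 -N4 "$dir/claude" | tr -d ' \n')
  machine=$(od -An -tx1 -j18 -N2 "$dir/claude" | tr -d ' \n')
  if [ "$magic" != "7f454c46" ] || [ "$machine" != "3e00" ]; then
    echo "$dir/claude is not an x86-64 ELF binary" >&2
    return 1
  fi

  echo "preflight ok"
}
```

Running `preflight && terraform init` would catch a macOS or arm64 binary before
it gets baked into a `linux/amd64` image.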

## Deploy

Terraform creates the ECR repository but does **not** build/push the image, so
the apply is two passes: a targeted apply to create the repo, then build/push,
then the full apply.

```bash
cp terraform.tfvars.example terraform.tfvars   # edit it
terraform init

# Pin providers in your copy (run once, then commit .terraform.lock.hcl and drop
# its .gitignore line). versions.tf pins by range only, so without a committed
# lock file each init installs the newest in-range build. A lock covering every
# platform keeps hashes consistent across machines/CI and turns provider
# upgrades into reviewable diffs.
terraform providers lock -platform=linux_amd64 -platform=linux_arm64 \
  -platform=darwin_amd64 -platform=darwin_arm64 -platform=windows_amd64

# 1. Create just the ECR repository (the -target warning is expected):
terraform apply -target=aws_ecr_repository.repo

# 2. Build and push the image (gateway.yaml and the RDS CA bundle are baked in;
#    the COPY sources are context-relative — the build context `..` is aws/, so
#    `claude`, `gateway.yaml`, and `rds-global-bundle.pem`).
#    The CA bundle is the trust anchor for the connection string's
#    sslmode=verify-full (AWS rotates it; download it when absent — don't commit it):
curl -fL --proto '=https' -o ../rds-global-bundle.pem \
  https://truststore.pki.rds.amazonaws.com/global/global-bundle.pem
aws ecr get-login-password --region us-east-1 \
  | docker login --username AWS --password-stdin <account-id>.dkr.ecr.us-east-1.amazonaws.com
docker build --platform=linux/amd64 --provenance=false \
  -f ../Dockerfile --build-arg CLAUDE_BINARY=claude --build-arg GATEWAY_CONFIG=gateway.yaml \
  -t <account-id>.dkr.ecr.us-east-1.amazonaws.com/claude-gateway:<version> ..
docker push <account-id>.dkr.ecr.us-east-1.amazonaws.com/claude-gateway:<version>

# 3. Set image_tag in terraform.tfvars to the tag you pushed, then full apply:
terraform apply
```
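
Since Terraform never touches the image itself, it may be worth confirming that
the tag really landed in ECR before step 3. A minimal sketch, assuming the
repository is named `claude-gateway` as in the commands above; `pushed_digest`
is a hypothetical helper:

```bash
# Hypothetical helper: print the digest of a pushed tag.
# $1 = region, $2 = image tag. The AWS CLI exits non-zero if the tag is absent.
pushed_digest() {
  aws ecr describe-images --region "$1" \
    --repository-name claude-gateway \
    --image-ids "imageTag=$2" \
    --query 'imageDetails[0].imageDigest' --output text
}
```

Chaining it as `pushed_digest us-east-1 <version> && terraform apply` skips the
apply when the push failed or the tag is mistyped.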

Set in `terraform.tfvars`:

- `region`, `vpc_id`, `private_subnet_ids`, `corporate_cidr`
- `acm_certificate_arn`: the certificate for your internal gateway hostname
  (`gateway.yaml`'s `public_url` host), served by the ALB's HTTPS listener
- `image_tag`: the tag you built and pushed in step 2 above. The repo enforces
  **immutable tags**, so a `gateway.yaml` edit means a rebuild under a **new**
  tag and an `image_tag` bump (`../setup.sh` automates this by tagging
  `<version>-cfg<sha8-of-gateway.yaml>`)
- **`oidc_client_secret`** — required (the ECS tasks inject `latest` of this
  secret at start; with no version they fail with
  `ResourceInitializationError`). Terraform creates the secret + version from it.
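
A tag in the `<version>-cfg<sha8-of-gateway.yaml>` shape can be built by hand. A
minimal sketch that uses the first eight hex characters of the
file's SHA-256 (check `../setup.sh` for the exact rule it uses); `cfg_tag` is a
hypothetical helper:

```bash
# Hypothetical helper: derive an image tag from the version and the config bytes.
# This helper uses the first 8 hex characters of the SHA-256 digest.
# On macOS, `shasum -a 256` can stand in for sha256sum.
cfg_tag() {
  local version="$1" config="${2:-../gateway.yaml}" sha8
  [ -f "$config" ] || return 1
  sha8=$(sha256sum < "$config" | cut -c1-8)
  printf '%s-cfg%s\n' "$version" "$sha8"
}
```

A config edit changes the digest and therefore the tag, so the push does not
collide with an existing immutable tag.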

## Tear down

To tear down a trial, set `deletion_protection = false`, run `terraform apply`,
then run `terraform destroy`. The intermediate apply records the change on RDS
and the ALB and flips RDS to `skip_final_snapshot`. The provider checks these
values in **state**, not config, so destroy would still refuse without it.
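
A minimal sketch of that ordering, passing the switch with `-var` (which takes
precedence over `terraform.tfvars`) instead of editing the file; `teardown` is a
hypothetical wrapper:

```bash
# Hypothetical wrapper: write the unprotected values into state first,
# and destroy only if that apply succeeded. Both commands still prompt.
teardown() {
  terraform apply -var 'deletion_protection=false' &&
    terraform destroy -var 'deletion_protection=false'
}
```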

The same switch drives the Secrets Manager recovery window. The three secrets
have **fixed names**, and a secret deleted with the default 30-day recovery
window keeps its name reserved, so a later `terraform apply` fails with a
name conflict until the window elapses. With `deletion_protection = false`,
destroy deletes them immediately (`recovery_window_in_days = 0`). If you
destroyed a deployment that still had `deletion_protection = true` (or tore
down an older copy of this module), purge the secrets scheduled for deletion
before re-applying:

```bash
for s in gateway-postgres-url gateway-jwt-secret gateway-oidc-client-secret; do
  aws secretsmanager delete-secret --secret-id "$s" --force-delete-without-recovery
done
```
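
That loop also removes secrets that are still in use, so a read-only look first
is cheap insurance. A minimal sketch using the `DeletedDate` field, which
`describe-secret` returns only for secrets scheduled for deletion;
`secret_status` is a hypothetical helper:

```bash
# Hypothetical helper: report the state of the three fixed-name secrets.
secret_status() {
  local s deleted
  for s in gateway-postgres-url gateway-jwt-secret gateway-oidc-client-secret; do
    if deleted=$(aws secretsmanager describe-secret --secret-id "$s" \
        --query DeletedDate --output text 2>/dev/null); then
      # Text output renders a missing field as "None".
      if [ "$deleted" = "None" ]; then
        echo "$s: active"
      else
        echo "$s: scheduled for deletion"
      fi
    else
      # The call failed: the secret is gone, or credentials/permissions are off.
      echo "$s: not found or not readable"
    fi
  done
}
```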

## Guard rails

Tuned so accidental deletion is hard but greenfield teardown stays easy:

- `deletion_protection` (variable, default `true`) on RDS and the ALB blocks
  accidental deletion; set it to `false` when you intend to `terraform destroy`.
  The same switch controls RDS `skip_final_snapshot`, so a protected instance
  always leaves a final snapshot.
- ECR tags are **immutable** and images are **scanned on push**, so a deployed
  tag can never be silently re-pointed at different bytes. For production, also
  restrict push rights on the repo to your CI / image-promotion pipeline rather
  than operator credentials.
- The IAM roles carry only the walkthrough's least-privilege policies. The task
  role gets Bedrock invoke on the Anthropic model ARNs. The execution role gets
  `secretsmanager:GetSecretValue` on exactly the three secrets this module
  creates (by ARN), plus the AWS-managed ECS execution policy. Inline policies
  are scoped to these roles, so nothing else in the account is touched.
- TLS everywhere it terminates: the ALB listener pins
  `ELBSecurityPolicy-TLS13-1-2-2021-06` (no TLS 1.0/1.1), and the store
  connection uses `sslmode=verify-full` against the RDS CA bundle baked into
  the image, with `rds.force_ssl=1` enforcing TLS server-side.
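
Two of these settings are easy to spot-check against the live account. A minimal
sketch, assuming the repository is named `claude-gateway`, the HTTPS listener is
on port 443, and the AWS CLI's default region matches the deployment;
`check_guard_rails` is a hypothetical helper:

```bash
# Hypothetical helper: confirm the ALB TLS policy and ECR tag immutability.
check_guard_rails() {
  local dns arn policy mutability
  dns=$(terraform output -raw alb_dns_name) || return 1

  # Find the ALB by DNS name, then read the policy on its 443 listener.
  arn=$(aws elbv2 describe-load-balancers --output text \
    --query "LoadBalancers[?DNSName=='$dns'].LoadBalancerArn") || return 1
  policy=$(aws elbv2 describe-listeners --load-balancer-arn "$arn" --output text \
    --query 'Listeners[?Port==`443`].SslPolicy') || return 1

  # Assumption: the repository name is claude-gateway.
  mutability=$(aws ecr describe-repositories --repository-names claude-gateway \
    --output text --query 'repositories[0].imageTagMutability') || return 1

  echo "tls=$policy tags=$mutability"
  [ "$policy" = "ELBSecurityPolicy-TLS13-1-2-2021-06" ] &&
    [ "$mutability" = "IMMUTABLE" ]
}
```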

## Private access

The ALB is **internal** with `ip_address_type = "ipv4"` (a dual-stack internal
ALB publishes public-range AAAA records, which the CLI's `/login`
private-network check rejects), and its security group admits only
`corporate_cidr` on 443. Reaching it from on-prem requires your existing
routing into the VPC (Direct Connect / VPN). That plumbing is
**operator / network-team-owned**; this module does not create it.
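
A developer machine can sanity-check how a hostname resolves before trying
`/login`. A minimal sketch that treats "private" as RFC 1918 IPv4 with no AAAA
records; that is an approximation chosen here, not the CLI's actual check, and
`check_private_dns` is a hypothetical helper that needs `dig`:

```bash
# Hypothetical helper: succeed only if $1 resolves purely to RFC 1918 IPv4.
# Assumption: this approximates, and may differ from, the CLI's own check.
check_private_dns() {
  local host="$1" addrs ip

  # IPv6 answers contain a colon; CNAME lines in +short output do not.
  if dig +short "$host" AAAA | grep -q ':'; then
    echo "$host publishes AAAA records" >&2
    return 1
  fi

  # Keep only dotted-quad answers; grep fails when there are none.
  addrs=$(dig +short "$host" A | grep -E '^[0-9.]+$') || {
    echo "$host has no A records" >&2
    return 1
  }

  for ip in $addrs; do
    case "$ip" in
      10.* | 192.168.* | 172.1[6-9].* | 172.2[0-9].* | 172.3[01].*) ;;
      *) echo "$ip is not an RFC 1918 address" >&2; return 1 ;;
    esac
  done
  echo "$host resolves privately"
}
```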

After the apply, give developers a privately resolvable hostname: in a Route 53
private hosted zone, alias the host of `gateway.yaml`'s `public_url` to the ALB
(`alb_dns_name` / `alb_zone_id` outputs). Your ACM certificate can't cover the
ALB's own `*.elb.amazonaws.com` name, so clients must use your hostname.
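
One way to create that alias from the two outputs, sketched with the AWS CLI and
assuming the private hosted zone already exists and is associated with the VPC;
`alias_gateway` and its arguments are hypothetical:

```bash
# Hypothetical helper: upsert an A-record alias to the ALB.
# $1 = ID of your private hosted zone, $2 = host part of public_url.
alias_gateway() {
  local zone="$1" host="$2" alb_dns alb_zone batch
  alb_dns=$(terraform output -raw alb_dns_name) || return 1
  alb_zone=$(terraform output -raw alb_zone_id) || return 1

  # AliasTarget.HostedZoneId is the ALB's zone, not your private zone.
  batch=$(printf '{
    "Changes": [{
      "Action": "UPSERT",
      "ResourceRecordSet": {
        "Name": "%s",
        "Type": "A",
        "AliasTarget": {
          "HostedZoneId": "%s",
          "DNSName": "%s",
          "EvaluateTargetHealth": false
        }
      }
    }]
  }' "$host" "$alb_zone" "$alb_dns")

  aws route53 change-resource-record-sets \
    --hosted-zone-id "$zone" --change-batch "$batch"
}
```

Only an `A` alias is created, matching the IPv4-only ALB, and `UPSERT` keeps the
call safe to rerun.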

The tasks run in the private subnets with no public IP; all egress (Bedrock,
the IdP, Secrets Manager, ECR, CloudWatch Logs) goes through the NAT gateway.
To keep Bedrock traffic off the public path, create a `bedrock-runtime`
interface VPC endpoint and point the upstream's `base_url` at it (see
`../gateway.yaml.example`); the IdP still needs internet egress.
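
A minimal sketch of creating that endpoint outside this module. It assumes you
supply a security group that admits 443 from the tasks, and that the first DNS
entry is the regional name (worth confirming in the console);
`bedrock_endpoint` and its arguments are hypothetical:

```bash
# Hypothetical helper: create the endpoint and print a candidate base_url.
# Usage: bedrock_endpoint <region> <vpc-id> <sg-id> <subnet-id>...
bedrock_endpoint() {
  local region="$1" vpc="$2" sg="$3" id dns
  shift 3

  # Private DNS is off because base_url targets the endpoint-specific name.
  id=$(aws ec2 create-vpc-endpoint --region "$region" \
    --vpc-id "$vpc" --vpc-endpoint-type Interface \
    --service-name "com.amazonaws.${region}.bedrock-runtime" \
    --subnet-ids "$@" --security-group-ids "$sg" \
    --no-private-dns-enabled \
    --query 'VpcEndpoint.VpcEndpointId' --output text) || return 1

  # Assumption: DnsEntries[0] is the regional (not per-AZ) name.
  dns=$(aws ec2 describe-vpc-endpoints --region "$region" \
    --vpc-endpoint-ids "$id" \
    --query 'VpcEndpoints[0].DnsEntries[0].DnsName' --output text) || return 1

  echo "https://$dns"
}
```

Because `base_url` lives in `gateway.yaml`, the change takes effect only after an
image rebuild under a new tag.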

## Remote state (recommended for teams)

Add a backend so state is shared and locked (and out of git):

```hcl
# backend.tf
terraform {
  backend "s3" {
    bucket       = "<your-tf-state-bucket>"
    key          = "claude-gateway/ecs"
    region       = "us-east-1"
    use_lockfile = true # S3-native locking (Terraform >= 1.10); or set dynamodb_table
  }
}
```
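
The bucket has to exist before `terraform init` can use it. A minimal bootstrap
sketch, assuming `us-east-1` as in the backend block (other regions also need
`--create-bucket-configuration LocationConstraint=<region>`); versioning and the
public-access block are suggestions, and `bootstrap_state` is a hypothetical
helper:

```bash
# Hypothetical helper: create the state bucket, then move local state into it.
# $1 must match the bucket name in backend.tf.
bootstrap_state() {
  local bucket="$1"
  aws s3api create-bucket --bucket "$bucket" --region us-east-1 || return 1

  # Versioning keeps earlier state files recoverable.
  aws s3api put-bucket-versioning --bucket "$bucket" \
    --versioning-configuration Status=Enabled || return 1

  # State holds secrets, so block every form of public access.
  aws s3api put-public-access-block --bucket "$bucket" \
    --public-access-block-configuration \
    BlockPublicAcls=true,IgnorePublicAcls=true,BlockPublicPolicy=true,RestrictPublicBuckets=true \
    || return 1

  # Copies any existing local state to the new backend (prompts first).
  terraform init -migrate-state
}
```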

## After deploy

- Create the Route 53 alias from `terraform output alb_dns_name` and
  `terraform output alb_zone_id`.
- Register `<public_url>/oauth/callback` on the Okta OIDC web app and make sure
  `public_url` in `../gateway.yaml` matches the host you aliased.
- To ship a new gateway version **or a config edit**, rerun the docker build/push
  under a new tag and bump `image_tag`; Terraform does not build the image.
  Secrets-only rotations roll the service without a rebuild (the task definition
  stamps a hash of the managed secret values), but a `gateway.yaml` edit reaches
  the container only through the rebuilt image.
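
The tag bump itself can be scripted. A minimal sketch, assuming
`terraform.tfvars` has a single unindented `image_tag = "..."` line;
`bump_image_tag` is a hypothetical helper:

```bash
# Hypothetical helper: rewrite the image_tag line in a tfvars file.
# Assumption: the key is unindented; any trailing comment on that line is dropped.
bump_image_tag() {
  local tag="$1" file="${2:-terraform.tfvars}"
  grep -q '^image_tag[[:space:]]*=' "$file" || return 1

  # -i.bak works with both GNU and BSD sed. The backup can contain
  # oidc_client_secret, so remove it once the edit succeeds.
  sed -i.bak "s|^\(image_tag[[:space:]]*=[[:space:]]*\).*|\1\"$tag\"|" "$file" &&
    rm -f "$file.bak"
}
```

After pushing the new image, `bump_image_tag <new-tag> && terraform apply` rolls
the service. Editing the file (rather than passing `-var`) keeps later applies
from reverting to the old tag.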
