# Claude Gateway on Google Cloud

Reference deployment artifacts for running Claude Gateway on GCP with Agent
Platform (formerly Vertex AI) as the upstream: Cloud Run or GKE, Cloud SQL for
PostgreSQL, Secret Manager, and service-account auth to Agent Platform.
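
As a rough illustration of how these pieces connect, here is a minimal sketch of
the service-account side for the Cloud Run variant: enable the APIs, create one
identity, and grant it access to Agent Platform and Secret Manager.
The project ID and the `run` and `provision_identity` helpers are for
illustration; the account name and the roles are the ones the walkthrough uses.

```shell
#!/bin/sh
set -eu

# Placeholder project ID and the walkthrough's account name; override them via the environment.
PROJECT_ID="${PROJECT_ID:-my-project}"
SA_NAME="${SA_NAME:-claude-gateway}"
SA_EMAIL="${SA_NAME}@${PROJECT_ID}.iam.gserviceaccount.com"

# Hypothetical helper: print the command unless DRY_RUN is set to something other than 1.
run() {
  if [ "${DRY_RUN:-1}" = "1" ]; then echo "$*"; else "$@"; fi
}

# Hypothetical helper: enable APIs, create the service account, bind roles.
provision_identity() {
  run gcloud services enable run.googleapis.com sqladmin.googleapis.com \
    secretmanager.googleapis.com aiplatform.googleapis.com --project="$PROJECT_ID"
  run gcloud iam service-accounts create "$SA_NAME" --project="$PROJECT_ID"
  # The Agent Platform and Secret Manager roles, granted project-wide here.
  for role in roles/aiplatform.user \
    roles/secretmanager.secretAccessor; do
    run gcloud projects add-iam-policy-binding "$PROJECT_ID" \
      --member="serviceAccount:${SA_EMAIL}" --role="$role" --condition=None
  done
}

provision_identity
```

The script only prints the commands by default, so you can review them before
running it with `DRY_RUN=0`. For tighter scoping, consider granting the secret
accessor role on individual secrets instead of the whole project.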

The files in this directory are a working example, not a supported production
deployment. Adapt them to your own environment.

- **Walkthrough**: https://code.claude.com/docs/en/claude-apps-gateway-on-gcp

| File | Purpose |
|---|---|
| `setup.sh` | Scripts the walkthrough end to end via `gcloud` |
| `Dockerfile` | Runtime image for the `claude gateway` binary |
| `gateway.yaml.example` | Gateway config template for GCP (Agent Platform upstream, Google Workspace as the identity provider) |
| `terraform/` | Provisions the full architecture (two-pass apply; see `terraform/README.md`) |
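
One possible way to get started with these files is sketched below: report any
missing CLI tools, then make an editable copy of the config template without
overwriting earlier edits. The target name `gateway.yaml`, the tool list, and both
helper functions are assumptions for illustration; the walkthrough may handle the
config file differently.

```shell
#!/bin/sh
set -eu

# Hypothetical helper: print each named tool that is not on PATH.
missing_tools() {
  for tool in "$@"; do
    command -v "$tool" >/dev/null 2>&1 || echo "missing tool: $tool"
  done
}

# Hypothetical helper: copy the template, dropping the ".example" suffix.
# Assumption: gateway.yaml is a suitable name for the edited copy.
init_config() {
  src="${1:-gateway.yaml.example}"
  dst="${src%.example}"
  if [ ! -f "$src" ]; then
    echo "missing template: $src" >&2
    return 1
  fi
  if [ -e "$dst" ]; then
    echo "keeping existing $dst"
    return 0
  fi
  cp "$src" "$dst"
  echo "created $dst"
}

# Assumption: gcloud for setup.sh, terraform for terraform/.
missing_tools gcloud terraform

# Copy only when run from the directory that holds the template.
if [ -f gateway.yaml.example ]; then
  init_config
fi
```

Because an existing copy is left alone, the script is safe to rerun after you
start editing the config.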
