# Claude Gateway — Terraform (Cloud Run)

Terraform equivalent of `../setup.sh`: provision and manage the gateway with
`terraform apply`. It covers the same scope ([walkthrough](https://code.claude.com/docs/en/claude-apps-gateway-on-gcp) §1–7): APIs →
service account + IAM → Artifact Registry repo → VPC + Private Services Access (PSA) →
private-IP Cloud SQL (PG16) → secrets → Cloud Run with Direct VPC egress.

## Files

| File | Purpose |
|------|---------|
| `versions.tf` | Provider pins (google, random) |
| `variables.tf` | All inputs (defaults match `setup.sh`'s) |
| `main.tf` | Resources |
| `outputs.tf` | Service URL, OAuth redirect URI, SA, DB info |
| `terraform.tfvars.example` | Copy to `terraform.tfvars` and edit |

## Prerequisites

1. **`../gateway.yaml` created and filled in.** Copy the template first
   (`cp ../gateway.yaml.example ../gateway.yaml`), then replace every `REPLACE_ME`;
   Terraform reads this file, and a precondition fails the run if any remain.
   Leave `public_url` at its placeholder for the first apply, then set it to the
   `run.app` URL (the `service_url` output) or your load balancer (LB) hostname
   and re-apply. `gateway.yaml` is gitignored; the committed template is
   `gateway.yaml.example`.
2. A **remote backend** for shared use (see "Remote state" below). State holds
   secrets, so never commit it.
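
The first prerequisite can be checked locally before running Terraform. This is a
minimal sketch: `check_gateway_yaml` is a hypothetical helper.

```bash
# Hypothetical helper, not part of this module.
# Usage: check_gateway_yaml [path]   (defaults to ../gateway.yaml)
check_gateway_yaml() {
  local file="${1:-../gateway.yaml}"
  if [ ! -f "${file}" ]; then
    echo "missing ${file}: copy it from gateway.yaml.example" >&2
    return 1
  fi
  # grep -n succeeds on a match and prints each offending line with its number.
  if grep -n 'REPLACE_ME' "${file}" >&2; then
    echo "unfilled placeholders remain in ${file}" >&2
    return 1
  fi
  echo "ok: ${file}"
}
```

For example, `check_gateway_yaml && terraform plan` only plans once the file is filled in.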

## Deploy

Terraform creates the Artifact Registry repo but does **not** build or push the
image, so the deploy takes two applies: a targeted apply that creates the repo
and, once the image is built and pushed, the full apply.

```bash
cp terraform.tfvars.example terraform.tfvars   # edit it
terraform init

# 1. Create just the Artifact Registry repo (the -target warning is expected):
terraform apply -target=google_artifact_registry_repository.repo

# 2. Download the public Claude Code linux-x64 release binary (it includes the
#    `gateway` subcommand; the Dockerfile picks it up at gcp/claude), verify its
#    sha256 against the release manifest, then build and push the image:
BASE="https://downloads.claude.ai/claude-code-releases"
VERSION="$(curl -fsSL --proto '=https' "${BASE}/latest")"
curl -fL --proto '=https' --proto-redir '=https' -o ../claude \
  "${BASE}/${VERSION}/linux-x64/claude"
WANT="$(curl -fsSL --proto '=https' "${BASE}/${VERSION}/manifest.json" \
  | tr -d '[:space:]' | grep -oE '"linux-x64"[^}]*' | grep -oE '[a-f0-9]{64}' | head -1)"
[ "$(openssl dgst -sha256 ../claude | awk '{print $NF}')" = "${WANT}" ] \
  && echo "sha256 OK" || { echo "checksum mismatch" >&2; rm -f ../claude; }
gcloud auth configure-docker us-east5-docker.pkg.dev --quiet
docker build --platform=linux/amd64 --provenance=false \
  -f ../Dockerfile -t "us-east5-docker.pkg.dev/<project>/claude-gateway/gateway:${VERSION}" ..
docker push "us-east5-docker.pkg.dev/<project>/claude-gateway/gateway:${VERSION}"

# 3. Full apply:
terraform apply
```

(`../setup.sh` §3 automates the same download-and-verify.)

Set in `terraform.tfvars`:

- `project_id`, `region`
- `image_tag` (the tag you built and pushed in step 2 above)
- **`oidc_client_secret`**: required. Terraform creates the secret and its
  version from this value; the Cloud Run service mounts the secret's `latest`
  version, so the deploy fails if no version exists.
- `invoker_iam_disabled` / `allow_unauthenticated`: the gateway runs its own
  OIDC, so the Cloud Run invoker IAM check must be opened or disabled.
  **Preferred:** `invoker_iam_disabled = true` (no `allUsers` binding; works
  under Domain Restricted Sharing, DRS). **Fallback:** `allow_unauthenticated = true`
  grants `run.invoker` to `allUsers`. That works in most orgs, but DRS orgs reject
  `allUsers`, so set it to `false` there; fronting the service with an LB is no
  workaround, because an LB does **not** bypass the IAM check. If org policy
  blocks both paths, use the GKE track.
- `ingress`: defaults to **internal-only** (no public URL). Claude Code's `/login`
  only accepts gateway hosts on private addresses, so public ingress cannot serve
  clients; complete the two-pass OAuth bootstrap from inside the VPC (or from a
  corporate network connected via Private Service Connect). See "Private access" below.
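
The preferred combination of these settings can be sketched as follows.
`render_tfvars` is a hypothetical helper; the variable names come from the list
above, while their types (strings and booleans) are assumed, so check them against
`variables.tf`.

```bash
# Hypothetical helper: prints a minimal terraform.tfvars to stdout.
# Assumption: the two invoker variables are booleans, the rest are strings.
# Usage: render_tfvars <project_id> <region> <image_tag>
render_tfvars() {
  cat <<EOF
project_id = "$1"
region     = "$2"
image_tag  = "$3"

# Preferred invoker setup: no allUsers binding, works under DRS.
invoker_iam_disabled  = true
allow_unauthenticated = false

ingress = "INGRESS_TRAFFIC_INTERNAL_ONLY"
EOF
}
```

The sketch omits `oidc_client_secret` so it can be supplied as the
`TF_VAR_oidc_client_secret` environment variable instead. A value in
`terraform.tfvars` takes precedence over the environment, and the secret ends up
in state either way.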

To tear down a trial, set `deletion_protection = false`, run `terraform apply` to
record that in state (the provider checks the value in **state**, not config, so
the destroy would otherwise still be refused), then run `terraform destroy`. The
destroy stops at the VPC network because the Private Services Access peering is
intentionally left in place (`deletion_policy = "ABANDON"`; see "Guard rails"
below). Once the Cloud SQL instance is gone, delete the peering manually and
re-run the destroy:

```bash
gcloud services vpc-peerings delete --service=servicenetworking.googleapis.com \
  --network=cc-gateway-vpc --project="<project>"
terraform destroy
```
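
The whole teardown sequence can be sketched as one function. `teardown_trial` is a
hypothetical helper; it assumes the Cloud SQL instance is managed as a
`google_sql_database_instance` resource and that the network keeps the
`cc-gateway-vpc` name.

```bash
# Hypothetical helper. Usage: teardown_trial <project>
teardown_trial() {
  local project="$1" state

  # 1. Record deletion_protection = false in state (-var overrides terraform.tfvars).
  terraform apply -var='deletion_protection=false' || return 1

  # 2. First destroy; expected to stop at the VPC network.
  if terraform destroy -var='deletion_protection=false'; then
    return 0
  fi

  # 3. Keep the peering while Cloud SQL is still in state.
  #    Assumption: the instance is a google_sql_database_instance resource.
  state="$(terraform state list)" || return 1
  if printf '%s\n' "${state}" | grep -q 'google_sql_database_instance'; then
    echo "Cloud SQL still in state; not deleting the peering" >&2
    return 1
  fi

  # 4. Delete the abandoned peering, then finish the destroy.
  gcloud services vpc-peerings delete --service=servicenetworking.googleapis.com \
    --network=cc-gateway-vpc --project="${project}" || return 1
  terraform destroy -var='deletion_protection=false'
}
```

The state check matters because the first destroy also exits non-zero for unrelated
errors or a declined prompt, and the peering should survive in those cases.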

## Guard rails

Tuned so accidental deletion is hard but greenfield teardown stays easy:

- `deletion_protection = true` (a variable, default `true`) on Cloud SQL and Cloud Run:
  blocks accidental deletion; set it to `false` and apply before `terraform destroy`.
- `disable_on_destroy = false` on APIs: tearing down the config never disables APIs.
- `deletion_policy = "ABANDON"` on the PSA peering: Terraform never tears down the
  service-networking peering (it's shared by every private-IP service on the
  VPC). On the dedicated VPC this module creates, that means `terraform destroy`
  stops at the network step; delete the peering manually per the teardown note
  above.
- IAM uses non-authoritative `_member` resources, so other project/secret bindings
  are never clobbered.
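
If you extend the module, the IAM guard rail is easy to break: `_iam_binding`
resources are authoritative for a role and `_iam_policy` resources for the whole
policy. A rough lint, assuming each resource header sits on one line
(`check_iam_members_only` is a hypothetical helper):

```bash
# Hypothetical helper. Usage: check_iam_members_only [dir]   (defaults to .)
# Assumption: `resource "type" "name"` headers are written on a single line.
check_iam_members_only() {
  local dir="${1:-.}"
  set -- "${dir}"/*.tf
  # An unmatched glob stays literal, so this catches a directory with no .tf files.
  if [ ! -f "$1" ]; then
    echo "no .tf files in ${dir}" >&2
    return 1
  fi
  if grep -nE 'resource[[:space:]]+"google_[a-z0-9_]+_iam_(binding|policy)"' "$@" >&2; then
    echo "authoritative IAM resources found" >&2
    return 1
  fi
  echo "ok"
}
```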

## Private access (internal ingress) — the default

By default the service has **no public URL** (`ingress = "INGRESS_TRAFFIC_INTERNAL_ONLY"`),
and there is no public-ingress option: Claude Code's `/login` rejects gateway hosts that
resolve to public addresses, so public exposure cannot serve clients. Reach the service
from inside the VPC, or via the private-access plumbing below.

With internal-only ingress, `public_url` stays the `run.app` URL (Google-managed cert), so
**no load balancer or certificate of your own is required**. Internal ingress alone,
however, does **not** let corporate on-prem clients reach `run.app`. That needs plumbing
**owned by the operator or network team**, which Cloud Run does **not** create for you;
confirm it is in place before relying on internal ingress:

1. A **Private Service Connect endpoint** for Google APIs (an internal VIP in the VPC).
2. A **Cloud DNS private zone for `run.app`** resolving `*.run.app` to that endpoint IP.
3. **On-prem routing** to the endpoint over Cloud VPN / Interconnect.
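
The DNS piece can be spot-checked from a client machine. A minimal sketch, assuming
`dig` is installed and the endpoint uses an RFC 1918 IPv4 address; both function
names are hypothetical, and this is not the check `/login` itself performs.

```bash
# Hypothetical helper: succeeds for 10/8, 172.16/12, and 192.168/16 addresses.
is_rfc1918() {
  case "$1" in
    10.*|192.168.*|172.1[6-9].*|172.2[0-9].*|172.3[01].*) return 0 ;;
    *) return 1 ;;
  esac
}

# Hypothetical helper. Usage: check_private_dns <hostname>
# Assumption: the endpoint IP is RFC 1918 space.
check_private_dns() {
  local ips ip
  # dig +short may also print CNAME targets; keep only the IPv4 lines.
  ips="$(dig +short A "$1" | grep -E '^[0-9]+(\.[0-9]+){3}$' || true)"
  if [ -z "${ips}" ]; then
    echo "$1 did not resolve" >&2
    return 1
  fi
  for ip in ${ips}; do
    if ! is_rfc1918 "${ip}"; then
      echo "$1 resolves to non-private ${ip}" >&2
      return 1
    fi
  done
  echo "private"
}
```

A pass only covers name resolution; clients still depend on the full set of
endpoint, zone, and routing.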

This plumbing is normally managed centrally in the network/hub project, so the module does
not provision it. See [Private networking and Cloud Run](https://cloud.google.com/run/docs/securing/private-networking).
For a greenfield trial without it, complete the OAuth bootstrap from inside the VPC,
e.g. with a browser proxied through an in-VPC VM (SSH SOCKS tunnel over IAP).
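
One way to set up that tunnel is sketched here. The function names and local port
`1080` are hypothetical, and the sketch assumes you supply a VM in the VPC, a
firewall rule allowing SSH from IAP's `35.235.240.0/20` range, and Private Google
Access on the subnet if the VM has no external IP.

```bash
# Hypothetical helper. Usage: open_socks_tunnel <vm> <zone> <project> [port]
# Assumption: the VM already exists and IAP SSH is allowed by the firewall.
# Arguments after -- go to ssh: -N runs no remote command, -D opens a local SOCKS proxy.
open_socks_tunnel() {
  gcloud compute ssh "$1" --zone="$2" --project="$3" --tunnel-through-iap \
    -- -N -D "${4:-1080}"
}

# Hypothetical helper. Usage: probe_gateway <url> [port]
# Prints the HTTP status; socks5h resolves the hostname on the VM side of the tunnel.
probe_gateway() {
  curl -sS -o /dev/null -w '%{http_code}\n' \
    --proxy "socks5h://localhost:${2:-1080}" "$1"
}
```

The tunnel runs in the foreground, so run
`probe_gateway "$(terraform output -raw service_url)"` from a second terminal, then
point the browser's SOCKS5 proxy at the same port with remote DNS enabled.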

For a **custom internal hostname or your own TLS cert**, use
`INGRESS_TRAFFIC_INTERNAL_LOAD_BALANCER` and front the service with your own internal
Application Load Balancer (also not provisioned by this module).
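
On the module side, that switch touches two values: `ingress` and `public_url`. A
minimal sketch, assuming each is a single-line entry in its file
(`use_internal_lb` is a hypothetical helper):

```bash
# Hypothetical helper. Usage: use_internal_lb <hostname> [tfvars] [gateway.yaml]
# Assumption: ingress and public_url are each written on one line.
use_internal_lb() {
  local host="$1" tfvars="${2:-terraform.tfvars}" yaml="${3:-../gateway.yaml}"

  # Drop any existing ingress line, then append the load-balancer setting.
  sed -i.bak -E '/^[[:space:]]*ingress[[:space:]]*=/d' "${tfvars}" || return 1
  printf '\ningress = "INGRESS_TRAFFIC_INTERNAL_LOAD_BALANCER"\n' >> "${tfvars}"

  # Rewrite the public_url value, keeping the key's indentation.
  sed -i.bak -E "s#^([[:space:]]*public_url:).*#\\1 \"https://${host}\"#" "${yaml}" || return 1

  # The backups may hold secrets and may not be gitignored, so remove them.
  rm -f "${tfvars}.bak" "${yaml}.bak"
}
```

Follow it with `terraform apply`, and make sure the redirect URI registered on the
OAuth client uses the new hostname.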

## Remote state (recommended for teams)

Add a backend so state is shared and locked (and out of git):

```hcl
# backend.tf
terraform {
  backend "gcs" {
    bucket = "<your-tf-state-bucket>"
    prefix = "claude-gateway/cloudrun"
  }
}
```
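
The bucket has to exist before the backend can use it. A minimal sketch of creating
it and moving existing local state in, assuming `backend.tf` already names the same
bucket (`setup_remote_state` is a hypothetical helper, and the bucket settings are
suggestions):

```bash
# Hypothetical helper. Usage: setup_remote_state <bucket> <project> <location>
# Assumption: backend.tf is in place and its bucket value matches <bucket>.
setup_remote_state() {
  # State holds secrets: use IAM-only access and block public access.
  gcloud storage buckets create "gs://$1" --project="$2" --location="$3" \
    --uniform-bucket-level-access --public-access-prevention || return 1

  # Versioning keeps earlier state files recoverable.
  gcloud storage buckets update "gs://$1" --versioning || return 1

  # Re-initialize and copy any existing local state into the new backend.
  terraform init -migrate-state
}
```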

## After deploy

- Read the endpoints with `terraform output service_url` and
  `terraform output oauth_redirect_uri`.
- Register the redirect URI on the Google OAuth client, and make sure `public_url`
  in `../gateway.yaml` matches the host.
- To ship a new gateway version, rerun the docker build/push under a new tag
  (Terraform does not build the image) and bump `image_tag`. A bare re-apply
  under an unchanged tag does **not** roll a new revision: Cloud Run resolves
  the tag to a digest only at revision creation, and an unchanged `image`
  attribute means no new revision.
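
The `public_url` check and the version bump can be sketched as follows. Both
function names are hypothetical; the sketch assumes single-line `public_url` and
`image_tag` entries, no load balancer in front of the service, and that
`../claude` already holds the new, checksum-verified binary.

```bash
# Hypothetical helper. Usage: check_public_url [gateway.yaml]
# Assumption: no LB, so public_url should equal the service_url output.
check_public_url() {
  local want got
  want="$(terraform output -raw service_url)" || return 1
  got="$(sed -nE 's/^[[:space:]]*public_url:[[:space:]]*"?([^"[:space:]]+)"?.*/\1/p' \
    "${1:-../gateway.yaml}" | head -1)"
  # Ignore a trailing slash on either side.
  [ "${got%/}" = "${want%/}" ]
}

# Hypothetical helper. Usage: ship_version <project> <region> <new_tag>
# Assumption: image_tag is a one-line quoted string in ./terraform.tfvars.
ship_version() {
  local image="$2-docker.pkg.dev/$1/claude-gateway/gateway:$3" current
  current="$(sed -nE 's/^[[:space:]]*image_tag[[:space:]]*=[[:space:]]*"([^"]*)".*/\1/p' \
    terraform.tfvars)"
  # Reusing the tag would not roll a revision, so refuse it up front.
  if [ -z "${current}" ] || [ "${current}" = "$3" ]; then
    echo "image_tag is missing or already set to $3" >&2
    return 1
  fi
  docker build --platform=linux/amd64 --provenance=false \
    -f ../Dockerfile -t "${image}" .. || return 1
  docker push "${image}" || return 1
  # Persist the bump so later applies do not revert to the old tag.
  sed -i.bak -E "s#^([[:space:]]*image_tag[[:space:]]*=).*#\\1 \"$3\"#" terraform.tfvars \
    || return 1
  rm -f terraform.tfvars.bak
  terraform apply
}
```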
